---
title: Troubleshoot the Plugins API
url: https://platform.claude.com/docs/en/manage-claude/plugins-api/troubleshooting
description: What to do when a content scan blocks a plugin version, when a scan ends errored, or when an upload through the Plugins API fails and you need to know whether it was stored.
---

Use this page when a content scan blocks a plugin version or an upload through the [Plugins API](https://platform.claude.com/docs/en/manage-claude/plugins-api) fails. Start with the section that fits what you see:

* **Members lost a plugin, or you cannot serve a version, because of its scan:** [If the scan blocks a version](https://platform.claude.com/docs/en/manage-claude/plugins-api/troubleshooting#if-the-scan-blocks-a-version)
* **`content_scan.status` is `errored`:** [If the scan ends in an error](https://platform.claude.com/docs/en/manage-claude/plugins-api/troubleshooting#errored-scans)
* **An upload failed, or its response was lost:** [If an upload fails](https://platform.claude.com/docs/en/manage-claude/plugins-api/troubleshooting#retrying-uploads)
* **An upload returned `registration_pending`, or members cannot use a plugin’s skills:** [If an upload returns `registration_pending`](https://platform.claude.com/docs/en/manage-claude/plugins-api/troubleshooting#run-the-registration-again)

For what each HTTP status and `error_code` means, see [Error responses](https://platform.claude.com/docs/en/manage-claude/plugins-api#error-responses) in the Plugins API guide.

## If the scan blocks a version

Use this section when a version’s [content scan](https://platform.claude.com/docs/en/manage-claude/plugins-api#content-scanning) has a result other than `pass` or `warn`, or is still `processing` after a time limit that you set, such as 15 minutes.

No field in this API shows whether content scanning is on, so follow this section unless you know that it is off. While scanning is off, a scan result normally blocks nothing, and you can go on with the version. If someone turns scanning on later, the stored result applies from then on.

If the withheld plugin is [organization-owned](https://platform.claude.com/docs/en/manage-claude/plugins-api#organization-owned-and-member-owned-plugins) and in a `manual` marketplace, you can give it back to members before you fix it by making an earlier version the [served version](https://platform.claude.com/docs/en/manage-claude/plugins-api#versions-and-the-served-version). This [pins](https://platform.claude.com/docs/en/manage-claude/plugins-api#pins) the plugin permanently, so your fix is served only when someone selects it as the served version. [Set `served_version_id`](https://platform.claude.com/docs/en/manage-claude/plugins-api#change-the-served-version) to an earlier version whose scan does not withhold the plugin. After your fixed version’s scan reads `pass` or `warn`, set `served_version_id` to the fixed version.
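
The following minimal sketch shows one way to choose that earlier version. The function name is hypothetical, and it assumes that the versions are parsed into dictionaries, ordered newest first, and have an `id` field. It is deliberately strict and accepts only a `completed` scan that reads `pass` or `warn`.

```python
from typing import Optional

SERVABLE = {"pass", "warn"}


def pick_rollback_version(versions: list, withheld_id: str) -> Optional[str]:
    """Return the newest earlier version whose scan reads pass or warn (hypothetical helper)."""
    # Assumption: `versions` is ordered newest first and each item has an `id`.
    ids = [version["id"] for version in versions]
    earlier = versions[ids.index(withheld_id) + 1:]
    for version in earlier:
        # An unscanned version has `content_scan: null`, so this skips it.
        scan = version.get("content_scan") or {}
        if scan.get("status") == "completed" and scan.get("assessment") in SERVABLE:
            return version["id"]
    return None  # No earlier version qualifies.
```

If the function returns an ID, that is a candidate value for `served_version_id`.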

| Result | What to do |
| ----- | ----- |
| Still `processing` | Do not upload the same files again. Check the scan again later. If it is still `processing` after you have reached your time limit several times, contact support. |
| `errored` | Follow [If the scan ends in an error](https://platform.claude.com/docs/en/manage-claude/plugins-api/troubleshooting#errored-scans), which says whether to upload the same files, changed files, or nothing. |
| `completed` with `fail` | Read `reason` for the main concern (see the [`content_scan` object](https://platform.claude.com/docs/en/manage-claude/plugins-api#content-scan-object)). Change the files and [store a new version](https://platform.claude.com/docs/en/manage-claude/plugins-api/troubleshooting#store-a-new-version). To accept the concern instead, see [Failed scans allowed in claude.ai](https://platform.claude.com/docs/en/manage-claude/plugins-api#failed-scans-allowed-in-claude-ai). |
| `completed` with `unknown` | [Store a new version](https://platform.claude.com/docs/en/manage-claude/plugins-api/troubleshooting#store-a-new-version). If it also reads `unknown` and you have nothing to change in the files, contact support. |

If a later read shows a different result, act on that result instead.
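
As a rough sketch, a script could poll the scan until its time limit and then map the result to the rows of the table. Here, `read_version` is a hypothetical function that reads the version and returns it as a dictionary. The function names, the step labels, and the 30-second interval are assumptions for illustration.

```python
import time
from typing import Callable, Optional


def wait_for_scan(read_version: Callable[[], dict], limit_s: float = 15 * 60,
                  interval_s: float = 30, sleep=time.sleep,
                  clock=time.monotonic) -> Optional[dict]:
    """Read the scan until it leaves `processing` or the time limit passes."""
    deadline = clock() + limit_s
    while True:
        scan = read_version()["content_scan"]  # `read_version` is hypothetical.
        if scan is None or scan["status"] != "processing" or clock() >= deadline:
            return scan
        sleep(interval_s)


def next_step(scan: Optional[dict]) -> str:
    """Map a scan to a step label. The labels are illustrative, not API values."""
    if scan is None:
        return "not_scanned"
    if scan["status"] == "processing":
        return "check_again_later"  # Do not upload the same files again.
    if scan["status"] == "errored":
        return "read_error_reason"
    steps = {
        "pass": "continue",
        "warn": "continue",
        "fail": "change_files_and_store_new_version",
        "unknown": "store_new_version",
    }
    return steps[scan["assessment"]]
```

Call `next_step` on the most recent read each time, so that a changed result replaces the earlier decision.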

In a [release pipeline](https://platform.claude.com/docs/en/manage-claude/plugins-api#publish-each-build-from-a-release-pipeline), how you check again and how you upload depend on where you are: [during the setup](https://platform.claude.com/docs/en/manage-claude/plugins-api/troubleshooting#during-the-setup) or at [a new build](https://platform.claude.com/docs/en/manage-claude/plugins-api/troubleshooting#for-a-new-build).

### During the setup

To check again, repeat the pipeline’s step **Check the scan of the version you want served**. While the scan is `processing`, you can also move to another version, but not by uploading the same files.

If the plugin is not pinned yet, members can lose it after an upload (see [Content scanning](https://platform.claude.com/docs/en/manage-claude/plugins-api#content-scanning)). To move to another version, take the first of these cases that fits. The version you move to becomes the version you want served.

1. **Another stored version has the content that you want served:** Repeat the step for that version.
2. **The plugin is not pinned, and the scan does not withhold its served version:** Complete the setup with the served version. Then, upload the new version through the pipeline’s steps for each new build.
3. **Any other case:** [Upload a new version](https://platform.claude.com/docs/en/manage-claude/plugins-api#create-a-version) and repeat the step for it. If it gets the same result and you have nothing more to change in the files, do not upload again. Contact support.
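
Because the first case that fits wins, the order of the checks matters. This minimal sketch encodes that order. The function, its parameters, and the action labels are hypothetical, and it assumes that you already know whether another stored version has the content you want.

```python
from typing import Optional, Tuple


def move_during_setup(matching_version_id: Optional[str], pinned: bool,
                      served_version_id: Optional[str],
                      served_is_withheld: bool) -> Tuple[str, Optional[str]]:
    """Return an (action, version ID) pair. All names here are hypothetical."""
    # Case 1: another stored version already has the wanted content.
    if matching_version_id is not None:
        return "check_scan", matching_version_id
    # Case 2: finish the setup on the served version, then upload as a new build.
    if not pinned and not served_is_withheld:
        return "finish_setup_then_upload_as_build", served_version_id
    # Case 3: the version ID is not known until the upload returns.
    return "upload_new_version", None
```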

### For a new build

The plugin is pinned, so members keep the served version in the meantime. If you need to upload files, upload them as the next build.

To check again in a later run, skip the upload and start at the pipeline’s step **Check the new version’s scan** with the version ID that you kept. You can still upload later builds. Stop checking this build after you promote a later one.
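
One possible way to decide where a run starts is sketched here. It assumes that your pipeline numbers its builds in increasing order and keeps a map from build number to the version ID that the upload returned. The function name and the labels are hypothetical.

```python
from typing import Dict, Optional, Tuple


def plan_run(build: int, kept_version_ids: Dict[int, str],
             last_promoted_build: Optional[int]) -> Tuple[str, Optional[str]]:
    """Pick the first step for a run of `build` (hypothetical helper)."""
    # Assumption: a higher build number means a later build.
    if last_promoted_build is not None and last_promoted_build >= build:
        return "stop", None  # This build or a later one is already promoted.
    if build in kept_version_ids:
        # The files are already stored, so skip the upload and check the scan.
        return "check_scan", kept_version_ids[build]
    return "upload", None
```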

## If the scan ends in an error

When `status` is `errored`, the [`content_scan` object](https://platform.claude.com/docs/en/manage-claude/plugins-api#content-scan-object) has no `assessment`, and `reason` says why the scan ended in an error. In this case, `reason` does not name a concern that the scan found in the files, so read `status` before you act on `reason`.

| `reason` | Meaning | What to do |
| ----- | ----- | ----- |
| `scan_invalid_archive` | The scan refused or could not process the version’s archive, so it never checked what the files say. Running the scan again does not help. | [Fix the archive](https://platform.claude.com/docs/en/manage-claude/plugins-api/troubleshooting#fix-an-archive-that-the-scan-refused). |
| `scan_did_not_finish` | The scan did not finish, or its result is no longer available. | [Get a new scan](https://platform.claude.com/docs/en/manage-claude/plugins-api/troubleshooting#get-a-new-scan). |
| `scan_unavailable` | The scan could not run, or its result is unavailable at the moment. | [Check the unavailable result](https://platform.claude.com/docs/en/manage-claude/plugins-api/troubleshooting#check-an-unavailable-result) before you do anything else. |
| `null` | A compliance configuration, such as customer-managed encryption keys or zero data retention, prevented the scan. | While the configuration is in place, no new scan can run: [store a new version](https://platform.claude.com/docs/en/manage-claude/plugins-api/troubleshooting#store-a-new-version), which is not scanned and reads `content_scan: null`. After the configuration is removed, [get a new scan](https://platform.claude.com/docs/en/manage-claude/plugins-api/troubleshooting#get-a-new-scan). |

A request that sends the `ce-plugins-2026-09-01` beta gets these values with hyphens in place of underscores (see [Plugins API prerequisites](https://platform.claude.com/docs/en/manage-claude/plugins-api#prerequisites)).

If a new scan of the same files ends `errored` with the same `reason`, do not upload those files again. Contact support.
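
A minimal sketch of these rules follows. It checks `status` first and accepts both the underscore and the hyphen spellings of `reason`. The function, its two flags, and the action labels are assumptions: your code has to know whether a compliance configuration is in place and whether this result repeats an earlier one for the same files.

```python
ACTIONS = {
    "scan_invalid_archive": "fix_archive",
    "scan_did_not_finish": "get_new_scan",
    "scan_unavailable": "check_unavailable_result",
}


def errored_action(scan: dict, compliance_config_active: bool = False,
                   same_reason_after_rescan: bool = False) -> str:
    """Map an errored scan to an action label (hypothetical helper and labels)."""
    if scan["status"] != "errored":
        # On a completed scan, `reason` is a concern, not an error cause.
        raise ValueError("this table applies only to errored scans")
    if same_reason_after_rescan:
        return "contact_support"
    reason = scan.get("reason")
    if reason is None:
        return "store_new_version" if compliance_config_active else "get_new_scan"
    # The beta spells these values with hyphens, so normalize them first.
    return ACTIONS[reason.replace("-", "_")]
```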

### Fix an archive that the scan refused

Change the files and then [store a new version](https://platform.claude.com/docs/en/manage-claude/plugins-api/troubleshooting#store-a-new-version). Causes of `scan_invalid_archive` include the following:

* **Very repetitive content:** See [Repetitive files](https://platform.claude.com/docs/en/manage-claude/plugins-api#repetitive-files) for the limit and the fix.
* **Two file paths that differ only in letter case, Unicode normalization, or trailing dots and spaces:** Rename one of the files. This can happen in a plugin synchronized from Git, for example with `Read.md` and `read.md`.
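
You can look for such paths before you upload. This sketch uses Unicode canonical caseless matching and strips trailing dots and spaces from each path segment. That approximates the rule above. The scan’s exact comparison might differ, and the function names are hypothetical.

```python
import unicodedata
from collections import defaultdict
from typing import Iterable, List


def collision_key(path: str) -> str:
    """Reduce a path to a key that ignores case, normalization, and trailing dots or spaces."""
    segments = []
    for segment in path.split("/"):  # Assumption: paths use forward slashes.
        segment = segment.rstrip(". ")
        # Canonical caseless form: NFD(casefold(NFD(text))).
        folded = unicodedata.normalize("NFD", segment).casefold()
        segments.append(unicodedata.normalize("NFD", folded))
    return "/".join(segments)


def find_collisions(paths: Iterable[str]) -> List[List[str]]:
    """Return each group of distinct paths that share a key."""
    groups = defaultdict(set)
    for path in paths:
        groups[collision_key(path)].add(path)
    return [sorted(group) for group in groups.values() if len(group) > 1]


print(find_collisions(["Read.md", "read.md", "notes.md"]))
# [['Read.md', 'read.md']]
```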

### Store a new version

Where you store the new version depends on the plugin’s owner and [marketplace](https://platform.claude.com/docs/en/manage-claude/plugins-api#marketplaces):

* **An organization-owned plugin in a `manual` marketplace:** [Upload a version](https://platform.claude.com/docs/en/manage-claude/plugins-api#create-a-version). If the plugin is not pinned, members can lose it (see [Content scanning](https://platform.claude.com/docs/en/manage-claude/plugins-api#content-scanning)).
* **A member-owned plugin in a `manual` marketplace:** Its owner stores new versions in claude.ai. This API cannot upload to it.
* **A plugin in a marketplace synchronized from Git:** Change the files in the repository. The next synchronization stores the new version. Someone who manages the marketplace can start one in claude.ai, but this API cannot.
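
Only the first case can be automated through this API, so a script might check it before it tries an upload. In this sketch, the function, its `organization_owned` flag, and the returned labels are hypothetical, and `source` is the marketplace's source: `manual` for uploads, or `github`, `gitlab`, or `public_git` for a marketplace synchronized from Git.

```python
def where_to_store(organization_owned: bool, source: str) -> str:
    """Say where a new version is stored (hypothetical helper and labels)."""
    if source in ("github", "gitlab", "public_git"):
        # These sources are synchronized from a Git repository.
        return "change_files_in_repository"
    if source != "manual":
        raise ValueError(f"unhandled marketplace source: {source}")
    if organization_owned:
        return "upload_through_api"
    return "owner_stores_in_claude_ai"  # This API cannot upload to it.
```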

### Get a new scan

This API has no request for a new scan, and reading a version through it never starts one. There are two ways to get a new scan of the same files:

* **Upload the same files again:** For an organization-owned plugin in a `manual` marketplace, [upload them as a new version](https://platform.claude.com/docs/en/manage-claude/plugins-api#create-a-version). The new version gets its own scan.
* **Retry the scan in claude.ai:** If claude.ai offers a retry, it scans the [waiting version](https://platform.claude.com/docs/en/manage-claude/plugins-api#versions-and-the-served-version) or, if there is none, the served version. It cannot scan any other version, such as a pipeline’s new build.

If neither way is open to you, contact support.
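
The following sketch lists the ways that are open for a given version. The function, its parameters, and the labels are hypothetical, and `retry_offered` stands for what you see in claude.ai, not for a field of this API.

```python
from typing import List, Optional


def new_scan_options(version_id: str, organization_owned: bool,
                     manual_marketplace: bool, retry_offered: bool,
                     waiting_id: Optional[str], served_id: Optional[str]) -> List[str]:
    """Return the ways to get a new scan of the same files (hypothetical helper)."""
    options = []
    if organization_owned and manual_marketplace:
        options.append("upload_same_files")
    # A retry scans the waiting version or, if there is none, the served version.
    retry_target = waiting_id if waiting_id is not None else served_id
    if retry_offered and version_id == retry_target:
        options.append("retry_in_claude_ai")
    return options or ["contact_support"]
```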

### Check an unavailable result

When scan results are unavailable, every scanned version in the response reads `scan_unavailable`, even one whose scan is `completed`. To tell whether results are unavailable for every version or only this version’s scan could not run, follow these steps:

1. Read the version again after a few minutes. If the result has changed, act on the new result.
2. Otherwise, [list the plugin’s versions](https://platform.claude.com/docs/en/manage-claude/plugins-api#list-a-plugins-versions). If this version shows a different result there, act on that result.
3. If another scanned version in that response does not read `scan_unavailable`, this version’s scan could not run. [Get a new scan](https://platform.claude.com/docs/en/manage-claude/plugins-api/troubleshooting#get-a-new-scan).
4. Otherwise, results might still be unavailable, so do not upload. Go back to step 1.

Stop after a time limit that you set, such as 1 hour. At that point, if no version of the plugin has ever had a `pass` or `warn` scan, get a new scan. Otherwise, try again later.
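
These steps and the time limit can be sketched as one loop. Here, `get_version` and `list_versions` are hypothetical functions that wrap the two reads and return dictionaries with an assumed `id` field. The 5-minute interval and the labels are also assumptions, and `ever_passed` comes from your own records because the current results might be unreadable.

```python
import time
from typing import Callable, Optional


def is_unavailable(scan: Optional[dict]) -> bool:
    """Return True if a scan reads `scan_unavailable`, in either spelling."""
    if scan is None or scan["status"] != "errored":
        return False
    return (scan.get("reason") or "").replace("-", "_") == "scan_unavailable"


def check_unavailable(version_id: str, get_version: Callable[[str], dict],
                      list_versions: Callable[[], list], ever_passed: bool,
                      limit_s: float = 3600, interval_s: float = 300,
                      sleep=time.sleep, clock=time.monotonic) -> str:
    """Run steps 1 to 4 until a decision or the limit (hypothetical helper)."""
    deadline = clock() + limit_s
    while clock() < deadline:
        sleep(interval_s)
        # Step 1: read the version again.
        if not is_unavailable(get_version(version_id)["content_scan"]):
            return "act_on_new_result"
        versions = list_versions()
        # Step 2: the list might show a different result for this version.
        if any(v["id"] == version_id and not is_unavailable(v["content_scan"])
               for v in versions):
            return "act_on_new_result"
        # Step 3: another scanned version is readable, so this scan could not run.
        if any(v["id"] != version_id and v["content_scan"] is not None
               and not is_unavailable(v["content_scan"]) for v in versions):
            return "get_new_scan"
        # Step 4: results might still be unavailable, so loop without uploading.
    return "try_again_later" if ever_passed else "get_new_scan"
```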

## If an upload fails

This section applies to [Create a plugin](https://platform.claude.com/docs/en/manage-claude/plugins-api#create-a-plugin) and [Create a version](https://platform.claude.com/docs/en/manage-claude/plugins-api#create-a-version). No endpoint accepts an `Idempotency-Key`. A repeated upload can therefore store the same files twice, and a single version cannot be deleted. Before you send a failed upload again, use the response to tell whether it was stored:

| Response to the upload | Was it stored? | What to do |
| ----- | ----- | ----- |
| `400`, `401`, `403`, or `413` | No | Fix the cause (see the endpoint’s section and [Error responses](https://platform.claude.com/docs/en/manage-claude/plugins-api#error-responses)). |
| `409` | Almost never | For `plugin_name_taken`, first [check whether your own earlier attempt made the plugin](https://platform.claude.com/docs/en/manage-claude/plugins-api/troubleshooting#find-out-whether-an-upload-was-stored). Otherwise, follow the failure table in [Create a plugin](https://platform.claude.com/docs/en/manage-claude/plugins-api#create-a-plugin) or [Create a version](https://platform.claude.com/docs/en/manage-claude/plugins-api#create-a-version). |
| `429` | No | Wait for the time in `retry-after` and then send the upload again (see [Rate limiting](https://platform.claude.com/docs/en/manage-claude/plugins-api#rate-limiting)). |
| `503` with `error_code: "registration_pending"` | Yes | [Run the registration again](https://platform.claude.com/docs/en/manage-claude/plugins-api/troubleshooting#run-the-registration-again). |
| `404` | Almost never | Check the IDs that you sent and the other causes of a `404` in [Error responses](https://platform.claude.com/docs/en/manage-claude/plugins-api#error-responses). If none fits, treat the response as a `5xx`. |
| Any other `5xx` or no response | It might have been | [Find out whether an upload was stored](https://platform.claude.com/docs/en/manage-claude/plugins-api/troubleshooting#find-out-whether-an-upload-was-stored). |

The table covers a single request, but the SDK can send several for one call (see [Retries by the SDK](https://platform.claude.com/docs/en/manage-claude/plugins-api/troubleshooting#retries-by-the-sdk)). The checks in this section are reads, so the key needs a read scope in addition to `write:plugins` (see [Scopes](https://platform.claude.com/docs/en/manage-claude/plugins-api#scopes)).
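
For a single request, the table can be sketched as a function. The function name, the labels, and the `known_404_cause` flag are hypothetical, and `None` stands for a lost response.

```python
from typing import Optional, Tuple


def after_failed_upload(status: Optional[int], error_code: Optional[str] = None,
                        known_404_cause: bool = False) -> Tuple[str, str]:
    """Return (was it stored, next action) for one request. Labels are illustrative."""
    if status in (400, 401, 403, 413):
        return "no", "fix_cause"
    if status == 409:
        if error_code == "plugin_name_taken":
            return "almost_never", "check_own_earlier_attempt"
        return "almost_never", "follow_failure_table"
    if status == 429:
        return "no", "wait_retry_after_then_resend"
    if status == 503 and error_code == "registration_pending":
        return "yes", "run_registration_again"
    if status == 404 and known_404_cause:
        return "almost_never", "fix_cause"
    # An unexplained 404 is treated like any other 5xx or a lost response.
    if status is None or status == 404 or 500 <= status <= 599:
        return "maybe", "find_out_whether_stored"
    raise ValueError(f"status {status} is not in the table")
```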

### Retries by the SDK

By default, the SDK and the [`ant` CLI](https://platform.claude.com/docs/en/cli-sdks-libraries/cli/quickstart) retry a failed request automatically (see [Retries](https://platform.claude.com/docs/en/api/errors#retries) in Claude API errors). One call can send the upload up to three times, and your code sees only the last response. An earlier attempt might have stored the upload, even when the last response indicates that nothing was stored. If the last response is a `429` or a `409` with no `error_code`, [find out whether an upload was stored](https://platform.claude.com/docs/en/manage-claude/plugins-api/troubleshooting#find-out-whether-an-upload-was-stored) before you send it again.

To send one request for each call, set `max_retries` (TypeScript and PHP: `maxRetries`; Java: `.maxRetries()`; C#: `MaxRetries`; Go: `option.WithMaxRetries()`) to `0` on the client that uploads. The CLI has no option that turns retries off.
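
The retry setting changes which responses call for a check before you resend. This minimal sketch shows that dependency. The function is hypothetical, `None` stands for a lost response, and it leaves out the `404` and `plugin_name_taken` cases.

```python
from typing import Optional


def must_check_before_resend(status: Optional[int], error_code: Optional[str],
                             max_retries: int) -> bool:
    """Return True if the upload might be stored without you knowing (hypothetical helper)."""
    if status == 503 and error_code == "registration_pending":
        return False  # The files are known to be stored.
    if status is None or status >= 500:
        return True  # Uncertain even for a single request.
    # With retries on, these responses can hide an earlier attempt that was stored.
    hides_earlier_attempt = status == 429 or (status == 409 and error_code is None)
    return max_retries > 0 and hides_earlier_attempt
```

With retries off, a `429` describes the only request that was sent, so no check is needed. With the CLI, pass a value greater than `0`.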

### If an upload returns `registration_pending`

`registration_pending` means that the files were stored, but the server did not finish registering the new version’s skills with claude.ai. Registration is the step that makes the skills usable by members. Only an upload to a plugin that is not [pinned](https://platform.claude.com/docs/en/manage-claude/plugins-api#pins) can return this error.

Uploading the same files once more runs the registration again. It also stores one more identical version, which is normally served at once. Members can then lose the plugin (see [Content scanning](https://platform.claude.com/docs/en/manage-claude/plugins-api#content-scanning)).

1. Upload the same files again. Do this even if the response has `x-should-retry: false`, and even if the first version’s scan is still `processing`. How you upload depends on the endpoint that returned the error:

   * **Create a plugin:** The plugin was created, so do not send the create again. A resend returns `409 plugin_name_taken`. Instead, upload the files as a version of `details.plugin_id`.
   * **Create a version:** The version was stored as `details.plugin_version_id`. Send the same request again. If the response has a `retry-after` header, wait that long first.

2. If the new upload succeeds, go on with the version in its response.

3. If the new upload also returns `registration_pending`, read that response’s `x-should-retry` header:

   * **`true`:** The server treats the failure as temporary. Wait for the time in `retry-after` and then repeat step 1. Each upload stores one more version, so stop at a limit of your own.
   * **`false`:** Stop and contact support with the `request_id`.
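
These steps can be sketched as a bounded loop. `UploadResult` and `upload_version` are hypothetical stand-ins for your own response handling, and `upload_version` is assumed to send the same files to **Create a version** (for `details.plugin_id` after a create). The sketch also assumes lowercase header names, a `retry-after` value in seconds, and a limit of three uploads.

```python
import time
from dataclasses import dataclass, field
from typing import Callable, Dict, Optional


@dataclass
class UploadResult:
    """Hypothetical summary of one upload response."""
    ok: bool
    version_id: Optional[str] = None
    error_code: Optional[str] = None
    request_id: Optional[str] = None
    headers: Dict[str, str] = field(default_factory=dict)


def rerun_registration(first: UploadResult,
                       upload_version: Callable[[], UploadResult],
                       max_uploads: int = 3, sleep=time.sleep) -> Optional[str]:
    """Upload again after `registration_pending` and return the new version ID."""
    last = first
    for _ in range(max_uploads):  # Each upload stores one more version.
        sleep(float(last.headers.get("retry-after", 0)))  # Assumed to be seconds.
        # The first resend ignores `x-should-retry` on the original response.
        last = upload_version()
        if last.ok:
            return last.version_id
        if last.error_code != "registration_pending":
            raise RuntimeError(f"different failure: {last.error_code}")
        if last.headers.get("x-should-retry") != "true":
            raise RuntimeError(f"contact support with request_id {last.request_id}")
    raise RuntimeError(f"limit reached, last request_id {last.request_id}")
```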

If you stop and an earlier version worked, you can serve that version again. This pins the plugin, which cannot be undone. [Set `served_version_id`](https://platform.claude.com/docs/en/manage-claude/plugins-api#change-the-served-version) to that version, and the server registers its skills again.

No field shows whether a stored upload completed its registration. An upload that failed in another way can also leave it incomplete. If members cannot use the plugin’s skills, first rule out the version’s scan and the plugin’s [installation settings](https://platform.claude.com/docs/en/manage-claude/plugins-api#installation-settings). What to do next depends on the pin:

* **The plugin is not pinned:** Follow the steps in this section.
* **The plugin is pinned:** Upload the files as a new version and then set `served_version_id` to that version. While the plugin is pinned, an upload alone registers nothing, and neither does setting `served_version_id` to the version that is already served.

### Find out whether an upload was stored

After a `5xx`, a lost response, or an error that might follow your own retry, check what the first attempt stored.

A plugin or a version is yours if its `created_by` is an `api_actor` with your key’s `api_key_id`. You can read that ID from an earlier upload that you made with the same key. If you do not know the ID, or several runs share the key, also compare the version’s `release_notes` with the value that you uploaded. For this comparison to work, give each build its own `release_notes` value. For a plugin, read the version that its `latest_version_id` names. If `release_notes` is `null` or you cannot tell for another reason, treat the plugin or version as not yours.
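
A minimal sketch of this ownership test follows. The function is hypothetical, and it assumes that `created_by` is an object whose `type` field holds `api_actor`. Check the actual shape in a response before you rely on it.

```python
from typing import Optional


def is_mine(created_by: Optional[dict], release_notes: Optional[str],
            my_release_notes: str, my_api_key_id: Optional[str] = None,
            key_is_shared: bool = False) -> bool:
    """Return True only when the record clearly came from this upload (hypothetical helper)."""
    actor = created_by or {}
    # Assumption: the actor kind is stored in a `type` field.
    if actor.get("type") != "api_actor":
        return False
    if my_api_key_id is not None and actor.get("api_key_id") != my_api_key_id:
        return False
    if my_api_key_id is None or key_is_shared:
        # The key alone is not enough, so compare the per-build release notes.
        return release_notes is not None and release_notes == my_release_notes
    return True
```

For a plugin, pass the plugin’s `created_by` and the `release_notes` of the version that `latest_version_id` names.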

**After Create a plugin**, send the create again. A marketplace normally holds only one plugin with a given name, so the response is the check:

* **Success:** The first attempt almost certainly stored nothing. Go on with this response.
* **`409 plugin_name_taken`:** If the response has a `details.plugin_id`, [get that plugin](https://platform.claude.com/docs/en/manage-claude/plugins-api#get-a-plugin). If it is yours and its `created_at` is not earlier than your first attempt, go on with it. Allow for a difference between your clock and the server’s. In any other case, see `plugin_name_taken` in [Error responses](https://platform.claude.com/docs/en/manage-claude/plugins-api#error-responses).
* **Any other response:** Go back to the table in [If an upload fails](https://platform.claude.com/docs/en/manage-claude/plugins-api/troubleshooting#retrying-uploads).
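
One way to interpret the second create response is sketched here. `get_plugin` and `is_mine` are hypothetical functions that read the plugin and apply the ownership test described in this section. The 2-minute clock allowance, the labels, and the ISO 8601 format of `created_at` are assumptions.

```python
from datetime import datetime, timedelta, timezone
from typing import Callable, Optional


def after_second_create(status: int, error_code: Optional[str], details: dict,
                        get_plugin: Callable[[str], dict],
                        is_mine: Callable[[dict], bool],
                        first_attempt: datetime,
                        skew: timedelta = timedelta(minutes=2)) -> str:
    """Interpret the response to a repeated create. `first_attempt` is timezone-aware."""
    if 200 <= status < 300:
        return "use_this_response"
    if status == 409 and error_code == "plugin_name_taken":
        plugin_id = details.get("plugin_id")
        if plugin_id is not None:
            plugin = get_plugin(plugin_id)  # Hypothetical read.
            # Assumption: `created_at` is ISO 8601, possibly with a `Z` suffix.
            created = datetime.fromisoformat(plugin["created_at"].replace("Z", "+00:00"))
            # Subtract `skew` to allow for a server clock that runs behind yours.
            if is_mine(plugin) and created >= first_attempt - skew:
                return "use_existing_plugin"
        return "see_plugin_name_taken"
    return "back_to_upload_table"


# Record the time just before the first create, and pass it as `first_attempt`.
first_attempt_at = datetime.now(timezone.utc)
```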

**After Create a version**, compare the plugin’s versions with the `latest_version_id` that you recorded before the upload:

1. [List the plugin’s versions](https://platform.claude.com/docs/en/manage-claude/plugins-api#list-a-plugins-versions) and look at those that are newer than the one you recorded. If you recorded none, look at those created since your first attempt.
2. If one of them is yours, go on with it.
3. Otherwise, send the upload again. If the first attempt is stored after all, the plugin ends up with two identical versions.
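
Steps 1 and 2 can be sketched as follows. The function and the `is_mine` callback are hypothetical. The sketch assumes that the list reaches back to the recorded version, and that each version has an `id` and an ISO 8601 `created_at`.

```python
from datetime import datetime, timezone
from typing import Callable, Optional


def parse_time(value: str) -> datetime:
    """Parse an assumed ISO 8601 timestamp into UTC."""
    return datetime.fromisoformat(value.replace("Z", "+00:00")).astimezone(timezone.utc)


def find_stored_version(versions: list, recorded_latest_id: Optional[str],
                        first_attempt: datetime,
                        is_mine: Callable[[dict], bool]) -> Optional[dict]:
    """Return your stored version, or None if you should send the upload again."""
    if recorded_latest_id is not None:
        # Keep the versions that are newer than the recorded one.
        recorded = next(v for v in versions if v["id"] == recorded_latest_id)
        since = parse_time(recorded["created_at"])
        candidates = (v for v in versions if parse_time(v["created_at"]) > since)
    else:
        candidates = (v for v in versions if parse_time(v["created_at"]) >= first_attempt)
    return next((v for v in candidates if is_mine(v)), None)
```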

If your upload was stored but members cannot use the plugin’s skills, see [If an upload returns `registration_pending`](https://platform.claude.com/docs/en/manage-claude/plugins-api/troubleshooting#run-the-registration-again).

Both checks apply even if the response has `x-should-retry: false`, which only warns against repeating the request without a check. Wait with backoff between uploads. When you reach a limit that you set, stop and contact support with the `request_id`.
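
For **Create a version**, the check, the backoff, and the limit might fit together as in this sketch, which uses exponential backoff. `upload`, `find_stored`, and `UncertainUpload` are hypothetical: `upload` is assumed to send one request and to raise `UncertainUpload` on a lost response or on any `5xx` other than a `503` with `error_code: "registration_pending"`, and `find_stored` runs the check. The delays and the limit of four attempts are also assumptions.

```python
import time
from typing import Callable, Optional


class UncertainUpload(Exception):
    """Hypothetical error: the upload might or might not be stored."""

    def __init__(self, request_id: Optional[str] = None):
        super().__init__(request_id)
        self.request_id = request_id


def upload_with_check(upload: Callable[[], dict],
                      find_stored: Callable[[], Optional[dict]],
                      max_attempts: int = 4, base_s: float = 2.0,
                      sleep=time.sleep) -> dict:
    """Resend only after a check finds no stored version of yours."""
    request_id = None
    for attempt in range(max_attempts):
        try:
            return upload()
        except UncertainUpload as error:
            request_id = error.request_id or request_id  # Keep the latest known ID.
        sleep(base_s * 2 ** attempt)  # Double the wait after each failed attempt.
        stored = find_stored()
        if stored is not None:
            return stored
    raise RuntimeError(f"contact support with request_id {request_id}")
```

Waiting before the check gives a slow first attempt time to appear in the list, which lowers the chance of a duplicate version.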
